# Claude Code Plugins

Anthropic's plugins are developed in [claude-plugins-official](https://github.com/anthropics/claude-plugins-official). The `claude-code-plugins` marketplace in this repository still lists them and installs them from `claude-plugins-official`. The `claude-opus-4-5-migration` plugin has been retired.

## What are Claude Code Plugins?

Claude Code plugins extend Claude Code with custom slash commands, specialized agents, Agent Skills, hooks, and MCP servers. You can share a plugin across projects and teams so that everyone uses the same tooling and workflows.
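
To make one of these components concrete, here is a minimal sketch of a custom slash command. It assumes a command is a Markdown prompt file in the plugin's `commands/` directory, with a `description` frontmatter field and an `$ARGUMENTS` placeholder for whatever the user types after the command. The names `example-plugin` and `summarize` are hypothetical.

```bash
# Use a scratch directory so no real project is touched.
plugin_dir="$(mktemp -d)/example-plugin"   # hypothetical plugin name
mkdir -p "$plugin_dir/commands"

# Assumption: the file name (summarize, hypothetical) becomes the command name,
# and the `description` field and $ARGUMENTS placeholder are supported.
# Quoting 'EOF' stops the shell from expanding $ARGUMENTS while writing the file.
cat > "$plugin_dir/commands/summarize.md" <<'EOF'
---
description: Summarize a file in three bullet points
---

Read $ARGUMENTS and summarize it in three bullet points.
EOF
```

Because the command is a plain text file, it can be versioned and reviewed like any other file in a shared repository.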

Learn more in the [official plugins documentation](https://docs.claude.com/en/docs/claude-code/plugins).

## Installation

To use plugins in your own projects:

1. Install Claude Code globally:

   ```bash
   npm install -g @anthropic-ai/claude-code
   ```

2. Navigate to your project and run Claude Code:

   ```bash
   cd path/to/your-project   # placeholder: replace with your project's path
   claude
   ```

3. Use the `/plugin` command to install plugins from marketplaces, or configure them in your project's `.claude/settings.json`.
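
The settings-file route in step 3 might look like the following sketch, which registers a marketplace and enables one plugin from it. The `extraKnownMarketplaces` and `enabledPlugins` keys, the `anthropics/claude-code` repository path, and the `plugin@marketplace` naming are assumptions to check against the official documentation; `example-plugin` is a hypothetical name.

```bash
# Scratch directory for a dry run; point this at your project root for real use.
project_dir="$(mktemp -d)"
settings="$project_dir/.claude/settings.json"
mkdir -p "$project_dir/.claude"

# Never clobber existing settings: merge the keys by hand in that case.
if [ -e "$settings" ]; then
  echo "$settings already exists; merge these keys manually" >&2
else
  # Assumptions: key names, repo path, and the plugin@marketplace format.
  # example-plugin is a hypothetical plugin name.
  cat > "$settings" <<'EOF'
{
  "extraKnownMarketplaces": {
    "claude-code-plugins": {
      "source": { "source": "github", "repo": "anthropics/claude-code" }
    }
  },
  "enabledPlugins": {
    "example-plugin@claude-code-plugins": true
  }
}
EOF
fi
```

Committing this file is one way to give a whole team the same plugin set, while `/plugin` suits interactive, one-off installs.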

For detailed plugin installation and configuration, see the [official documentation](https://docs.claude.com/en/docs/claude-code/plugins).

## Plugin Structure

Each plugin follows the standard Claude Code plugin structure:

```
plugin-name/
├── .claude-plugin/
│   └── plugin.json          # Plugin metadata
├── commands/                # Slash commands (optional)
├── agents/                  # Specialized agents (optional)
├── skills/                  # Agent Skills (optional)
├── hooks/                   # Event handlers (optional)
├── .mcp.json                # MCP server configuration (optional)
└── README.md                # Plugin documentation
```
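
As a starting point, the layout above can be scaffolded with a few commands. This is a minimal sketch: `example-plugin` is a hypothetical name, and the `name`, `version`, and `description` fields in `plugin.json` are assumed rather than a complete schema.

```bash
# Scratch directory for a dry run; use a real location for an actual plugin.
name="example-plugin"                 # hypothetical plugin name
root="$(mktemp -d)/$name"

# Component directories sit at the plugin root, beside .claude-plugin/.
for dir in .claude-plugin commands agents skills hooks; do
  mkdir -p "$root/$dir"
done

# Plugin metadata. Assumption: these three fields; check the docs for the full schema.
# EOF is unquoted here so that $name is substituted into the JSON.
cat > "$root/.claude-plugin/plugin.json" <<EOF
{
  "name": "$name",
  "version": "0.1.0",
  "description": "An example plugin"
}
EOF

# Stub documentation file.
printf '# %s\n' "$name" > "$root/README.md"
```

Delete any optional directory the plugin does not use. The sketch omits `.mcp.json`, which is only needed when the plugin ships MCP servers.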

## Contributing

New plugins belong in [claude-plugins-official](https://github.com/anthropics/claude-plugins-official).

## Learn More

- [Claude Code Documentation](https://docs.claude.com/en/docs/claude-code/overview)
- [Plugin System Documentation](https://docs.claude.com/en/docs/claude-code/plugins)
- [Agent SDK Documentation](https://docs.claude.com/en/api/agent-sdk/overview)
